AI as a learning partner

Lesson 3 · 45 min

In this lesson

By the end, you’ll be able to:

  • Distinguish between using AI to do work and using AI to learn
  • Apply the 4Ds specifically to learning contexts
  • Create an AI learning partner that enhances rather than replaces learning
  • Build a living learning journal that tracks your growth over time

Summary

This video explores the crucial difference between using AI to do work for you and using AI to actually learn. It walks through each of the 4Ds in a learning context:

  • Delegation means staying aware of what you're trying to learn (problem awareness) and choosing AI systems designed for education
  • Description means steering AI to act as a tutor or coach rather than an answer-giver
  • Discernment means honestly evaluating whether you're truly learning or just along for the ride
  • Diligence means following academic policies and being able to explain and stand behind all your work

The video emphasizes that genuine learning with AI takes more effort than shortcuts do, but it builds real understanding and skills that will serve you in exams, interviews, and your career.

Key takeaways

  • Use AI in ways that strengthen your knowledge and critical thinking skills, not weaken them
  • Effective learning with AI means staying in the driver's seat while AI challenges and supports you
  • AI should act as a coach or tutor, not a substitute player
  • You must be able to explain and apply everything you submit, even if AI helped
  • The harder path of genuine learning with AI leads to real capability and confidence

Exercises

This exercise helps you create two powerful learning tools: an AI study buddy configured for your needs, and a living learning journal that tracks your growth.

Configuring your AI learning partner

Estimated time: 15-30 minutes.

Start a new conversation with Claude (or your preferred AI assistant), or continue your conversation from Lesson 1.

Setting up your learning partner:

  • If starting fresh, share your learning context document from Lesson 1
  • Share the video transcripts from Lesson 1 and Lesson 2 to help the AI understand AI Fluency and the approach you are taking
  • Explain that you want to configure the AI as a study buddy for ongoing use
  • Specify that you want help learning, not completing assignments

Establishing the learning partner's role: Work with the AI to define how it should help you learn:

  • Ask it to always start by understanding what you're trying to learn before helping
  • Request that it ask you questions rather than give direct answers
  • Have it check your understanding before moving to new concepts
  • Ask it to provide practice problems that build on what you're studying
  • Request that it point out connections to things you've learned before

Creating your study protocols: Develop specific approaches for different learning needs, for example:

  • For problem-solving: “Guide me with hints and questions, don't solve it for me”
  • For concept review: “Test my understanding with progressively harder questions”
  • For exam prep: “Quiz me and explain why wrong answers are wrong (and why correct answers are correct)”
  • For writing: “Help me develop my own arguments through questioning”
  • For reading comprehension: “Ask me to explain key concepts in my own words”
  • For general planning: “Gather information from me about my various commitments so I can effectively plan out coursework and other activities I need to complete/attend”
  • For specific assignment planning: “Help me test my understanding of this assignment brief so I am sure I understand what is expected of me”
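If you are comfortable with a little code, the role rules and study protocols above can be combined into one reusable opening message. The following is a minimal sketch, not part of the required exercise: the names ROLE_RULES, PROTOCOLS, and build_prompt, the exact layout of the message, and the sample topic are all assumptions made for illustration. It calls no AI service; it only builds text for you to paste into a conversation.

```python
# Hypothetical names throughout; the rule wording is adapted from this lesson.
ROLE_RULES = [
    "Start by understanding what I'm trying to learn before helping.",
    "Ask me questions rather than giving direct answers.",
    "Check my understanding before moving to new concepts.",
    "Provide practice problems that build on what I'm studying.",
    "Point out connections to things I've learned before.",
]

# One instruction per learning need (only three of the lesson's protocols shown).
PROTOCOLS = {
    "problem-solving": "Guide me with hints and questions, don't solve it for me.",
    "concept review": "Test my understanding with progressively harder questions.",
    "writing": "Help me develop my own arguments through questioning.",
}


def build_prompt(need: str, topic: str) -> str:
    """Combine the fixed role rules with the protocol for one study session."""
    if need not in PROTOCOLS:
        raise ValueError(f"Unknown learning need: {need}")
    lines = ["You are my study buddy. Help me learn; do not complete my assignments."]
    lines += [f"- {rule}" for rule in ROLE_RULES]  # the same rules every session
    lines.append(f"Today's topic: {topic}")
    lines.append(f"Today's protocol: {PROTOCOLS[need]}")
    return "\n".join(lines)


# The topic is an assumed example; use one from your own coursework.
print(build_prompt("problem-solving", "integration by parts"))
```

Keeping the role rules separate from the protocols means the tutoring role stays constant while you swap the protocol to match each study session.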

Testing your learning partner:

  • Try a real example from your current coursework
  • See if the AI maintains its tutoring role or slips into just giving answers
  • Adjust the instructions if needed
  • Save the configuration instructions as a conversation guide for future use
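One rough way to spot the AI slipping out of its tutoring role is to look for replies that ask you nothing. The sketch below assumes you have copied the AI's replies into a list and treats a missing question mark as a warning sign. That heuristic, the name flag_answer_drift, and the sample replies are assumptions for illustration, not a method from the lesson.

```python
def flag_answer_drift(replies: list[str]) -> list[int]:
    """Return the 1-based positions of replies that contain no question mark."""
    # Assumed heuristic: a tutoring reply usually asks the learner something.
    return [i for i, reply in enumerate(replies, start=1) if "?" not in reply]


# Hypothetical replies from a session on integrating x * e^x.
replies = [
    "What have you tried so far on this problem?",
    "Which factor becomes simpler when you differentiate it?",
    "The answer is x*e^x - e^x + C.",
]
print(flag_answer_drift(replies))  # [3]
```

A flagged reply is only a prompt to reread it: a good hint may contain no question, and a reply can give away the answer and still end with one. Your own discernment remains the real test.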

Lesson reflection

After setting up both tools, ask yourself:

  • How were these exercises different from other AI interactions you have had in the past?

What's next

Now that you have your AI learning partner and journal set up, the next lesson will show you how to apply these same principles to career development. You'll learn to use AI strategically for job searching, interview prep, and professional growth while maintaining your authentic voice.