In this lesson

By the end, you’ll be able to:

  • Define what AI Fluency means and explain why it matters for your academic and professional future
  • Apply the 4D Framework (Delegation, Description, Discernment, Diligence) to your AI interactions
  • Recognize the difference between using AI for automation and using it for augmentation
  • Create a personal learning context document to guide future AI collaborations

The 4Ds - Understanding the AI Fluency Framework

AI Fluency Framework

Summary

This video introduces the 4D Framework (Delegation, Description, Discernment, and Diligence) as the foundation of AI Fluency. It emphasizes that AI Fluency is about augmentation (working with AI to add to your own work) rather than automation (having AI do the work for you), a distinction that is especially important in learning contexts.

The video explores each D in detail:

  • Delegation involves problem awareness, platform awareness, and task delegation
  • Description covers the product, process, and performance aspects of communicating with AI
  • Discernment applies critical evaluation to those same three aspects
  • Diligence ensures responsible, transparent, and accountable AI use

It also highlights how Description and Discernment work together in a continuous feedback loop, transforming AI from a tool into a thinking partner.

This video is an introduction to the framework. For the full breakdown and many practical exercises, check out the AI Fluency: Framework and foundations course.

Key takeaways

  • The 4Ds work together to create genuine AI Fluency
  • In a learning context, augmentation (working with AI) is more valuable than automation (AI doing the work for you)
  • Description and Discernment form a continuous improvement loop
  • These competencies remain relevant regardless of how AI technology evolves

Exercises

This foundational exercise helps you establish your learning context and goals, creating a reusable document for future AI collaborations. Always be careful when sharing information with an AI (or any computer system). Protect your privacy and the privacy of others.

Self-reflection

Estimated time: 5 minutes.

Before engaging with AI, clarify your own position as a learner. Consider the following three areas.

Academic context:

  • What are you studying and at what level (major, year, specific courses)?
  • What are your strongest and weakest subject areas?
  • What types of assignments do you typically work on?
  • What are your academic goals this term and beyond?

Learning style and challenges:

  • How do you learn best (visual, verbal, hands-on, etc.)?
  • What aspects of learning do you find most challenging?
  • Where do you typically need the most help or support?
  • What motivates you to learn and persist through difficulties?

AI experience and goals:

  • What experience do you already have with AI tools?
  • What concerns do you have about using AI in your studies?
  • What do you hope AI can help you achieve academically?
  • What boundaries do you want to set for AI use in your learning?

Reflection questions

  • What surprised you about articulating your learning needs?
  • How do you think having this context will improve your AI interactions?

What's next

In the next lesson, we'll explore using AI as a genuine learning partner. You'll discover the crucial difference between having AI do work for you and having it help you learn, create an AI study buddy configured for your needs, and build a learning journal system that tracks your real growth over time.