In this lesson

By the end, you’ll be able to:
  • Use AI thoughtfully for career exploration, skill building, job searching, and job applications
  • Create authentic application materials with AI support while maintaining your unique voice
  • Practice interview skills with AI as your coach
  • Build a strategic approach to career development that leverages AI appropriately

AI in career planning

Summary

This video explores how to use AI as a thinking partner for career planning rather than as a machine that makes decisions or creates generic content for you. It covers three main areas: career mapping (where AI provides information while you provide self-knowledge and values), skill building (where AI acts as a coach for developing specific capabilities), and job searching (where AI helps with research and practice while you maintain authenticity).

The video emphasizes that employers can immediately recognize generic AI-generated application materials, and that AI Fluency itself is becoming a valuable career skill worth highlighting. Throughout, the focus is on using AI to strengthen your career planning while keeping the way you present yourself authentic.

Key takeaways

  • Career planning combines AI's information gathering with your self-knowledge and values
  • Generic AI-generated resumes and cover letters are easily spotted and ineffective
  • AI excels at research, brainstorming, and practice, but you must drive the strategy
  • Skill building with AI requires specific goals and active practice, not passive consumption
  • AI Fluency is itself a valuable career skill to develop and showcase

Exercises

This exercise takes you through a complete career development process, using AI strategically at each stage. The timing is just a guideline, so don't feel like you need to rush anything!

Career exploration & self-discovery

Estimated time: 15 minutes.

Start a conversation with Claude (or an AI of your choice) about career exploration:

Setting up the conversation:

  • Share your academic background (or reuse your document from lesson 1) and any work experience
  • Explain that you're exploring career options and want the AI to help you research and reflect
  • Emphasize that you want to discover what's right for you, not have the AI decide for you

Information gathering with AI:

Ask the AI to help you research:

  • Careers that use the skills from your major in different ways
  • Emerging roles in your field of interest over the next 5-10 years
  • Real salary progressions and job market demand in your target locations
  • Day-to-day realities of roles you're considering
  • Multiple paths people have taken to reach positions you find interesting

Self-reflection with AI guidance:

Have the AI ask you questions to explore:

  • What energizes you versus what drains you in your current activities
  • What trade-offs you're willing to make (salary vs. flexibility, stability vs. growth)
  • Your values and how different careers might align with them
  • Your definition of success beyond just job titles
  • Which skills you genuinely enjoy using versus those you just happen to have

Creating your career map:

  • Ask the AI to summarize potential paths based on your discussion
  • Identify 2-3 roles that genuinely interest you
  • Note skill gaps between where you are and where you want to be
  • Save this exploration for reference

What's next

In our final lesson, we'll explore what it means to be "the human in the loop." You'll create a personal AI collaboration policy that reflects your values, develop guidelines for responsible AI use, and build a framework for continued growth in AI Fluency that will serve you throughout your academic and professional journey.