Being the human in the loop

Lesson 5 · 45 min

In this lesson

By the end, you’ll be able to:
  • Understand what it means to be "the human in the loop" in AI interactions
  • Create a personal AI collaboration policy that reflects your values
  • Develop guidelines for responsible AI use in your academic and professional life
  • Build a framework for continued growth in AI Fluency

Being the human in the loop & developing a personal commitment

Summary

This video explores what it means to be "the human in the loop": the decision-maker who steers AI interactions with judgment, creativity, and ethics. Being the human in the loop means you decide what to ask, evaluate whether AI outputs make sense, and bring your values to every interaction.

The video encourages you to create a personal AI collaboration policy that covers when you'll engage with AI (and when you won't), how you'll use it for learning, what you commit to being transparent about, and how you'll keep your skills sharp. It also stresses reflecting continually on your AI practice by asking questions like: Is this helping me grow? Am I developing the skills I need? Am I being honest about AI's role?

The video concludes that your humanity (your specific talents, experiences, and perspectives) remains uniquely valuable and irreplaceable.

Key takeaways

  • Being the "human in the loop" means maintaining decision-making control in all AI interactions
  • A personal commitment to responsible AI use helps navigate ethical complexities
  • Regular reflection on AI practice ensures continued growth and alignment with values
  • Your human insight, judgment, and care remain irreplaceable
  • AI Fluency is a journey of continuous learning and ethical development

Exercises

This exercise helps you develop a thoughtful, practical AI use policy that you'll actually follow.

Foundation Building

Estimated time: 10 minutes.

Go offline, reflect on everything you’ve learned in this course, and jot down your initial thoughts.

Exploring your values and boundaries:

Think through:

  • Your core values around learning, integrity, and achievement
  • Situations where you absolutely will not use AI (your "red lines")
  • Areas where AI support feels appropriate and beneficial
  • How you want others to perceive your AI use
  • What kind of professional you want to become

In addition, consider the perspectives of others:

  • How would you want your classmates to use AI?
  • How would you feel about the different ways your professor might use AI?
  • How would you want employees to use AI if you were an employer?
  • What uses of AI would make you uncomfortable if others did them?

What's next

Congratulations on completing AI Fluency for Students! You now have:

  • A framework (the 4Ds) for thoughtful AI interactions that are effective, efficient, ethical, and safe
  • An approach to AI-augmented learning that enhances rather than replaces your own talent, effort, and education
  • An approach to AI-augmented career planning and job seeking that keeps you authentic while helping you communicate your unique experiences more effectively
  • A personal AI policy that reflects your values and sets you up to be not just a responsible AI user but an AI leader

Take the final quiz in the next lesson to earn your completion badge for this course.