You've reached the final quiz for AI Fluency for students. Its 8 questions revisit the 4D Framework, the use of AI as a learning partner and in career planning, and what it means to be the human in the loop. A score of 80% or higher passes. Once you pass, your completion badge is added to your account, where you can view it and share a verifiable link.
Course quiz
Quiz, 6 min