Welcome to AI Fluency for students

Lesson 1 · 3 min

In this lesson

By the end, you’ll be able to:
  • Understand what this course covers
  • Explain why AI Fluency is an essential skill for students

Summary

This video introduces AI Fluency (using AI effectively, efficiently, ethically, and safely) and previews what you'll learn in our AI Fluency for Students course. Rather than focusing on short-lived tips or specific tools, the course explores enduring principles that help you make thoughtful decisions about when and how to use AI. The video outlines the course structure: it starts with the 4D Framework, then explores AI as a learning partner and career planning tool, and ends by discussing what it means to be "the human in the loop." The goal is to transform AI from a tool that does your work for you into a partner that helps you do your work better.

Key takeaways

  • AI Fluency goes beyond prompts and tools to focus on enduring principles
  • The course covers the 4D Framework, AI as a learning partner, career planning, and being "the human in the loop"
  • Being fluent means making thoughtful decisions about what to automate and what not to
  • The goal is to prepare you for a future where AI Fluency is essential